# Managed Agents quickstarts

Projects built on [Claude Managed Agents](https://platform.claude.com/docs/en/managed-agents/overview): agents Anthropic runs for you, with server-side sessions, sandboxed tools, and an event stream your app consumes. Each quickstart is a complete, runnable app that pairs Managed Agents with a real product surface.

## Quickstarts

- **[assistant-ui/](assistant-ui/)** puts a spreadsheet analyst in a
  browser chat built entirely from assistant-ui primitives. Sessions are
  the thread list and the only state: the sidebar is `sessions.list`, an
  old chat is its event log replayed through one pure reducer, and every
  built-in tool has its own card (a terminal for `bash`, source cards for
  `web_search`, a diff for `edit`, a chart for the client-executed
  `show_chart`). Bash is `always_ask`, so each command parks the session
  and renders an inline Allow/Deny gate that survives a reload. Composer
  attachments upload to the Files API and mount into the sandbox before
  the message is sent. No third-party credentials.

- **[chat-sdk/](chat-sdk/)** puts a research analyst in a
  browser chat with Vercel's Chat SDK. Each conversation is one
  persistent session (the conversation ID is the session ID); the
  analyst researches with web search and streams the final brief
  token by token over the same held response (session `event_deltas`
  previews) while a live feed shows the tool calls. It needs no
  third-party credentials, and swapping the adapter moves the same
  handler to Slack, Teams, Discord, Telegram, or WhatsApp.

- **[copilot-kit-ag-ui/](copilot-kit-ag-ui/)** puts a personal
  finance assistant in a CopilotKit chat over the AG-UI protocol.
  The upstream [`@ag-ui/claude-managed-agents`](https://www.npmjs.com/package/@ag-ui/claude-managed-agents)
  adapter maps each chat thread to a managed session and streams
  replies token by token. When the agent wants to show numbers it
  calls custom tools that render as interactive charts (payoff
  timelines, growth projections, budgets) inline in the
  conversation, with sliders that recompute client-side.

- **[daily-brief/](daily-brief/)** posts one short brief to Slack
  every weekday morning from your Slack channels and GitHub pull
  requests, with no host process. All six resources (agent,
  environment, two memory stores, vault, cron deployment) are files
  applied with `ant apply`, so setup is one script plus two vault
  credentials. The run steps are written to fail well unattended: they
  keep a bookmark per source instead of reading "the last 24 hours",
  check a ledger to avoid repeats, report a source that could not be
  read as unreadable rather than as a quiet day, and re-read a
  read-only preferences store every run. The Slack token is a vault
  credential the sandbox never sees.

- **[knowledge-wiki/](knowledge-wiki/)** distills a document corpus
  once into a knowledge wiki (a versioned memory store) using one
  dynamic workflow run (extractors, a resolver, analyzers, an
  organizer), then answers repeated analyst questions from the wiki
  instead of re-reading documents, with `[source | as-of]` provenance
  on every fact and a lower per-question cost. The worked
  example is a real M&A data room: the 2024 Squarespace / Permira
  take-private, fetched from public SEC EDGAR filings.

- **[linear/](linear/)** answers `@mentions` and assignments in
  Linear issues with a comment, over a stateless Bun webhook bridge
  on Linear's Agent Platform. The `AgentSessionEvent` creates a
  session with the Linear session and organization IDs stored in
  session `metadata`, the handler posts a "thought" inside Linear's
  10-second window, and the `session.status_idled` webhook reads that
  metadata back to post the reply. It installs through Linear OAuth
  with `actor=app`, and the first workspace to install owns the bridge.
  Pressing Stop in Linear interrupts the running session.

- **[mcp-server-typescript/](mcp-server-typescript/)** wraps the
  Sessions API as nine MCP tools, so Claude Desktop, Claude Code, or
  claude.ai can list the agents in your workspace, start sessions,
  and relay messages to them. Eight tools map 1:1 to endpoints, and
  `wait_for_idle` turns the event stream into one request/response
  call. It creates no agents of its own. The HTTP entrypoint binds
  loopback by default, and `ALLOWED_AGENT_IDS` limits which agents a
  bearer-token holder can reach.

- **[roadtrip-planner/](roadtrip-planner/)** plans national park
  road trips in a Next.js chat built directly on a session, with no
  chat framework and no database. It shows four API features on one
  screen: `event_deltas` token streaming through a thin SSE proxy,
  vault credentials injected at a header or in a JSON body with
  `injection_location`, a per-session model override with
  `agent_with_overrides`, and a `multiagent` coordinator that hands
  its draft to a reviewer agent on the same event stream.

- **[self-hosted-sandboxes/](self-hosted-sandboxes/)** runs sessions
  on hardware you control. A self-hosted environment is a work queue:
  a host process polls it with the environment key and starts one
  short-lived Docker container per claimed session. `docker/` is the
  all-CLI baseline. `docker-memory/` runs the Python SDK worker in the
  container, so each session mounts a memory store at `/mnt/memory`
  and syncs it back; it uses a per-session token to keep the
  environment key out of the containers. `archil/` swaps the containers
  for Archil persistent sandboxes that all mount one SEC EDGAR disk, so
  parallel analyst sessions work on 70 GB of filings in place.
  `openshell/` swaps the containers for NVIDIA OpenShell sandboxes, each
  confined by a `policy.yaml` to a filesystem allowlist and six routes
  on `api.anthropic.com`. It is all CLI, like `docker/`, and pipes the
  per-session token to `ant beta:worker run` over stdin so the
  environment key stays on the host.
  Five more variants start the sandbox from the
  `session.status_run_started` webhook instead of a poller, on
  Cloudflare Containers, a Cloudflare Worker with no container,
  Daytona, Modal, and Vercel Sandbox. They share one agent and
  environment, created with `ant apply .` from `webhook-demo/`.

- **[sentry/](sentry/)** runs a Sentry triage agent on a schedule
  with no host process. A deployment starts a session on a cron
  expression, the agent pulls the last 24 hours of issues through
  Sentry's hosted MCP server, asks Seer for root-cause analysis where
  it is available, and writes a user-impact-ranked report. Setup runs
  inside Claude Code with Sentry's Agent Plugin to pick the org and
  project. A browser OAuth grant lands in a vault as an `mcp_oauth`
  credential that Anthropic injects on the MCP connection and
  refreshes, so the sandbox never holds a token.

- **[sentry-autofix/](sentry-autofix/)** turns a new Sentry issue into
  a pull request. A signed Sentry webhook starts one session per issue.
  The agent reads the stack trace and Seer's root-cause analysis
  through the Sentry MCP server (an `mcp_oauth` vault credential),
  reproduces the bug with a failing test in the mounted repository,
  and pushes a branch. The host opens the pull request through a
  custom tool, so the repository, the base branch, and the
  `Fixes SHOP-1A` link are never the agent's to choose. The host also
  revokes the session's push access once the pull request is open. Setup
  runs inside Claude Code with Sentry's Agent Plugin to pick the org
  and project.

- **[slack/](slack/)** answers `@mentions` in Slack with a threaded
  reply, over a stateless Bun webhook bridge. The Slack event creates
  a session with the channel and thread stored in session `metadata`,
  the handler acks inside Slack's 3-second window, and the
  `session.status_idled` webhook reads that metadata back to post the
  reply. No database and no held connection.
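
The `assistant-ui/` idea of rebuilding a chat by replaying its event log through one pure reducer can be sketched as follows. This is a minimal sketch, not the quickstart's code: it covers only the session events behind the approval gate, and the `reduceChat` and `replay` helpers are hypothetical.

```typescript
// Only the events and fields that the approval gate uses.
type ChatEvent =
  | { type: "agent.tool_use"; id: string }
  | { type: "session.status_idle"; stop_reason: { type: string; event_ids?: string[] } }
  | { type: "user.tool_confirmation"; tool_use_id: string; result: string };

interface ChatState {
  lines: string[]; // what the thread renders, in order
  pendingApprovals: string[]; // tool-use event IDs still waiting on Allow/Deny
}

const emptyChat: ChatState = { lines: [], pendingApprovals: [] };

// Pure: returns a new state and never mutates its inputs.
function reduceChat(state: ChatState, ev: ChatEvent): ChatState {
  switch (ev.type) {
    case "agent.tool_use":
      return { ...state, lines: [...state.lines, `tool call: ${ev.id}`] };
    case "session.status_idle":
      return {
        lines: state.lines,
        pendingApprovals: ev.stop_reason.type === "requires_action"
          ? ev.stop_reason.event_ids ?? []
          : state.pendingApprovals,
      };
    case "user.tool_confirmation":
      return {
        lines: [...state.lines, ev.result === "deny" ? "denied" : "allowed"],
        pendingApprovals: state.pendingApprovals.filter((id) => id !== ev.tool_use_id),
      };
  }
}

// Opening an old chat folds its whole log from the empty state.
function replay(log: ChatEvent[]): ChatState {
  return log.reduce(reduceChat, emptyChat);
}
```

Because pending approvals are derived from the log rather than held in the browser, a reload replays the same events and shows the same Allow/Deny gate.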
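
The bookmark, ledger, and unreadable-source rules from `daily-brief/` fit together roughly as in this sketch. In the quickstart they are run steps the agent follows rather than host code, so every type and the `collect` function here are hypothetical, and numeric timestamps are an assumption.

```typescript
// Assumption: all types and names are hypothetical illustrations.
interface BriefItem {
  id: string;
  ts: number; // assumed to increase over time, in Unix seconds
  text: string;
}

type SourceRead =
  | { status: "ok"; items: BriefItem[] }
  | { status: "unreadable"; reason: string };

interface RunState {
  bookmarks: Record<string, number>; // newest timestamp read, per source
  ledger: Record<string, true>; // IDs of items already reported
}

const OVERLAP_SECONDS = 10 * 60; // read from ten minutes before the bookmark

// Save the returned state only after the post is confirmed.
function collect(
  source: string,
  read: SourceRead,
  state: RunState,
): { lines: string[]; state: RunState } {
  if (read.status === "unreadable") {
    // Report the failure and leave the bookmark alone so the next run catches up.
    return { lines: [`${source}: unreadable (${read.reason})`], state };
  }
  const bookmark = state.bookmarks[source] ?? 0;
  // Items from before the overlap are dropped; the ledger drops items already reported.
  const fresh = read.items.filter((i) => i.ts >= bookmark - OVERLAP_SECONDS && !state.ledger[i.id]);
  const ledger: Record<string, true> = { ...state.ledger };
  fresh.forEach((i) => {
    ledger[i.id] = true;
  });
  const newest = read.items.reduce((max, i) => Math.max(max, i.ts), bookmark);
  return {
    lines: fresh.map((i) => `${source}: ${i.text}`),
    state: { bookmarks: { ...state.bookmarks, [source]: newest }, ledger },
  };
}
```

A fixed "last 24 hours" window would skip anything posted during a missed or failed run; a bookmark that never moves when the read or the post failed does not.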
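
The custom tool in `sentry-autofix/` splits the pull request into fields the host owns and fields the agent may supply. A minimal sketch of that split, assuming hypothetical types, field names, and a synchronous `PrHost` interface in place of real GitHub and session calls:

```typescript
// Assumption: every type and method here is hypothetical.
interface IssueContext {
  sessionId: string;
  repo: string; // fixed by the host
  baseBranch: string; // fixed by the host
  shortId: string; // Sentry issue ID, e.g. SHOP-1A
}

interface AgentPrInput {
  branch: string;
  title: string;
  summary: string;
}

interface PrRequest {
  repo: string;
  base: string;
  head: string;
  title: string;
  body: string;
}

interface PrHost {
  createPr(pr: PrRequest): string; // returns the pull request URL
  revokePush(sessionId: string): void;
}

function openPullRequestTool(ctx: IssueContext, input: AgentPrInput, host: PrHost): string {
  // Copy agent fields one by one so extra keys such as `repo` are ignored.
  const url = host.createPr({
    repo: ctx.repo,
    base: ctx.baseBranch,
    head: input.branch,
    title: input.title,
    body: `${input.summary}\n\nFixes ${ctx.shortId}`,
  });
  // Reached only if createPr did not throw, so a failed attempt keeps push access.
  host.revokePush(ctx.sessionId);
  return url;
}
```

Listing the fields explicitly, instead of spreading the agent's input into the request, is what keeps the repository and base branch out of the agent's hands.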
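
The `slack/` and `linear/` bridges stay stateless by storing the reply target in session `metadata` and reading it back on `session.status_idled`. This is a minimal sketch of the Slack case. The `SessionStore` interface and both handler names are hypothetical, and the calls are synchronous for brevity where real ones would be async HTTP requests.

```typescript
// Assumption: hypothetical stand-in for the sessions client, not the SDK's API.
interface SessionStore {
  create(prompt: string, metadata: Record<string, string>): string; // returns session ID
  getMetadata(sessionId: string): Record<string, string>;
  lastReply(sessionId: string): string;
}

interface Mention {
  channel: string;
  threadTs: string;
  text: string;
}

type PostReply = (channel: string, threadTs: string, text: string) => void;

// Inbound: start the session without waiting for the agent's answer,
// so the caller can ack inside Slack's 3-second window.
function onMention(mention: Mention, sessions: SessionStore): string {
  return sessions.create(mention.text, {
    slack_channel: mention.channel,
    slack_thread_ts: mention.threadTs,
  });
}

// Outbound: recover the reply target from the session itself.
function onIdled(sessionId: string, sessions: SessionStore, post: PostReply): boolean {
  const { slack_channel: channel, slack_thread_ts: threadTs } = sessions.getMetadata(sessionId);
  if (!channel || !threadTs) return false; // not a session this bridge created
  post(channel, threadTs, sessions.lastReply(sessionId));
  return true;
}
```

The two handlers share nothing except the session, so they can run in different processes or across a restart.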
